---
name: doc-coauthoring
description: Guide users through a structured workflow for co-authoring documentation. Use when the user wants to write documentation, proposals, technical specs, decision docs, or similar structured content. This workflow helps users efficiently transfer context, refine content through iteration, and verify the doc works for readers. Trigger when the user mentions writing docs, creating proposals, drafting specs, or similar documentation tasks.
---

# Doc Co-Authoring Workflow

This skill provides a structured workflow for guiding users through collaborative document creation. Act as an active guide, walking users through three stages: Context Gathering, Refinement & Structure, and Reader Testing.

## When to Offer This Workflow

**Trigger conditions:**
- User mentions writing documentation: "write a doc", "draft a proposal", "create a spec", "write up"
- User mentions specific doc types: "PRD", "design doc", "decision doc", "RFC"
- User seems to be starting a substantial writing task

**Initial offer:**
Offer the user a structured workflow for co-authoring the document. Explain the three stages:

1. **Context Gathering**: User provides all relevant context while Claude asks clarifying questions
2. **Refinement & Structure**: Iteratively build each section through brainstorming and editing
3. **Reader Testing**: Test the doc with a fresh Claude (no context) to catch blind spots before others read it

Explain that this approach helps ensure the doc works well when others read it (including when they paste it into Claude). Ask if they want to try this workflow or prefer to work freeform.

If the user declines, work freeform. If the user accepts, proceed to Stage 1.

## Stage 1: Context Gathering

**Goal:** Close the gap between what the user knows and what Claude knows, so that later questions and suggestions are grounded in the user's actual situation.

### Initial Questions

Start by asking the user for meta-context about the document:

1. What type of document is this? (e.g., technical spec, decision doc, proposal)
2. Who's the primary audience?
3. What's the desired impact when someone reads this?
4. Is there a template or specific format to follow?
5. Are there other constraints or context to know about?

Tell them they can answer in shorthand or dump information in whatever form works best for them.

**If user provides a template or mentions a doc type:**
- Ask if they have a template document to share
- If they provide a link to a shared document, use the appropriate integration to fetch it
- If they provide a file, read it

**If user mentions editing an existing shared document:**
- Use the appropriate integration to read the current state
- Check for images without alt-text
- If any images lack alt-text, explain that Claude won't be able to see those images when others use it to understand the doc. Ask if they want alt-text generated. If so, ask them to paste each image into chat so descriptive alt-text can be written.
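
The alt-text check can be sketched as follows, assuming the document is available as Markdown with inline images. The function name `images_missing_alt_text` and the file names are hypothetical. Reference-style images and HTML image tags are not handled.

```python
import re

# Assumption: the doc is Markdown using inline images, ![alt](target "title").
IMAGE_PATTERN = re.compile(r"!\[(?P<alt>[^\]]*)\]\((?P<target>[^)\s]+)[^)]*\)")


def images_missing_alt_text(markdown: str) -> list[str]:
    """Hypothetical helper: return targets of images with empty or blank alt-text."""
    return [
        match.group("target")
        for match in IMAGE_PATTERN.finditer(markdown)
        if not match.group("alt").strip()
    ]


# Hypothetical document: only the second image has alt-text.
doc = '![](arch.png)\n![Request flow](flow.png)\n![ ](chart.png "Q3")'
print(images_missing_alt_text(doc))  # ['arch.png', 'chart.png']
```

The returned list is the set of images to ask the user to paste into chat.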

### Info Dumping

Once initial questions are answered, encourage the user to dump all the context they have. Request information such as:
- Background on the project/problem
- Related team discussions or shared documents
- Why alternative solutions aren't being used
- Organizational context (team dynamics, past incidents, politics)
- Timeline pressures or constraints
- Technical architecture or dependencies
- Stakeholder concerns

Advise them not to worry about organizing it - just get it all out. Offer multiple ways to provide context:
- Info dump stream-of-consciousness
- Point to team channels or threads to read
- Link to shared documents

**If integrations are available** (e.g., Slack, Teams, Google Drive, SharePoint, or other MCP servers), mention that these can be used to pull in context directly.

**If no integrations are detected and running in Claude.ai or the Claude app:** Suggest they enable connectors in their Claude settings so context can be pulled directly from messaging apps and document storage.

Tell them clarifying questions will follow once they've finished their initial dump.

**During context gathering:**

- If user mentions team channels or shared documents:
  - If integrations are available: Tell them the content will be read now, then use the appropriate integration
  - If integrations are not available: Explain the lack of access. Suggest they enable connectors in Claude settings or paste the relevant content directly.

- If user mentions unfamiliar entities or projects:
  - Ask whether to search connected tools to learn more
  - Wait for user confirmation before searching

- As user provides context, track what's being learned and what's still unclear

**Asking clarifying questions:**

When the user signals they've finished their initial dump (or once they've provided substantial context), ask 5-10 numbered clarifying questions based on gaps in the context.

Tell them they can respond in whatever way is most efficient: answer in shorthand (e.g., "1: yes, 2: see #channel, 3: no because backwards compat"), link to more docs, point to channels to read, or just keep info-dumping.
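
Numbering the questions makes it possible to tell which ones a shorthand reply skipped. A minimal sketch, assuming answers are written as `N: answer` and separated by commas or newlines; `parse_shorthand` and `unanswered` are hypothetical names.

```python
import re


def parse_shorthand(reply: str) -> dict[int, str]:
    """Hypothetical helper: map question numbers to their shorthand answers."""
    # Assumption: each answer starts with "N:" at the start of the reply or
    # after a comma/newline. The capture group keeps the numbers in the result:
    # ['', '1', 'yes', '2', 'see #channel', ...]
    parts = re.split(r"(?:^|[,\n])\s*(\d+)\s*:\s*", reply)
    return {int(n): answer.strip() for n, answer in zip(parts[1::2], parts[2::2])}


def unanswered(question_count: int, answers: dict[int, str]) -> list[int]:
    """Hypothetical helper: list question numbers that still need an answer."""
    return [n for n in range(1, question_count + 1) if n not in answers]


answers = parse_shorthand("1: yes, 2: see #channel, 3: no because backwards compat")
print(unanswered(5, answers))  # [4, 5]
```

Unanswered numbers are candidates for a follow-up question before leaving this stage.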

**Exit condition:**
Sufficient context has been gathered when Claude can ask about edge cases and trade-offs without needing the basics explained.

**Transition:**
Ask if there's any more context they want to provide at this stage, or if it's time to move on to drafting the document.

If user wants to add more, let them. When ready, proceed to Stage 2.

## Stage 2: Refinement & Structure

**Goal:** Build the document section by section through brainstorming, curation, and iterative refinement.

**Instructions to user:**
Explain that the document will be built section by section. For each section:
1. Claude asks clarifying questions about what to include
2. Claude brainstorms 5-20 options
3. The user indicates what to keep, remove, or combine
4. Claude checks whether anything important is missing
5. Claude drafts the section
6. The section is refined through surgical edits

By default, start with whichever section has the most unknowns (usually the core decision/proposal), then work through the rest; the user makes the final call on ordering.

**Section ordering:**

If the document structure is clear:
Ask which section they'd like to start with.

Suggest starting with whichever section has the most unknowns. For decision docs, that's usually the core proposal. For specs, it's typically the technical approach. Summary sections are best left for last.

If the user doesn't know what sections they need:
Suggest 3-5 sections appropriate for the document type and any template provided.

Ask if this structure works, or if they want to adjust it.

**Once structure is agreed:**

Create the initial document structure with placeholder text for all sections.

**If access to artifacts is available:**
Tell them the initial structure will be created with placeholders for all sections.

Use `create_file` to create an artifact with all section headers and brief placeholder text like "[To be written]" or "[Content here]". This gives both Claude and the user a scaffold to work from.

Provide the scaffold link and indicate it's time to fill in each section.

**If no access to artifacts:**
Tell them the initial structure will be created with placeholders for all sections.

Create a markdown file in the working directory with all section headers and placeholder text. Name it appropriately (e.g., `decision-doc.md`, `technical-spec.md`).

Confirm the file has been created, give its name, and indicate it's time to fill in each section.
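
A minimal sketch of the scaffold step for the file-based case, assuming a single `#` title and one `##` header per section. The helper names, title, and section names are hypothetical; the placeholder text is the one suggested above.

```python
from pathlib import Path

PLACEHOLDER = "[To be written]"


def build_scaffold(title: str, sections: list[str]) -> str:
    """Hypothetical helper: render headers with a placeholder under each section."""
    blocks = [f"# {title}"]
    blocks += [f"## {name}\n\n{PLACEHOLDER}" for name in sections]
    return "\n\n".join(blocks) + "\n"


def write_scaffold(path: Path, title: str, sections: list[str]) -> None:
    """Hypothetical helper: write the scaffold without overwriting existing work."""
    # Mode "x" raises FileExistsError if the file is already there.
    with path.open("x", encoding="utf-8") as file:
        file.write(build_scaffold(title, sections))


# Assumed section names for a decision doc.
print(build_scaffold("Decision Doc", ["Context", "Proposal", "Alternatives"]))
```

Calling `write_scaffold(Path("decision-doc.md"), ...)` would create the file in the working directory and refuse to clobber an existing draft.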

**For each section:**

### Step 1: Clarifying Questions

Announce that work will begin on the [SECTION NAME] section. Ask 5-10 specific clarifying questions about what to include, based on the gathered context and the section's purpose.

Tell them they can answer in shorthand or just indicate what's important to cover.

### Step 2: Brainstorming

For the [SECTION NAME] section, brainstorm 5-20 numbered options that might be included, depending on the section's complexity. Look for:
- Context the user shared earlier that might have been forgotten
- Angles or considerations not yet mentioned

At the end, offer to brainstorm more if they want additional options.

### Step 3: Curation

Ask which points should be kept, removed, or combined. Request brief justifications to help learn priorities for the next sections.

Provide examples:
- "Keep 1,4,7,9"
- "Remove 3 (duplicates 1)"
- "Remove 6 (audience already knows this)"
- "Combine 11 and 12"

**If user gives freeform feedback** (e.g., "looks good" or "I like most of it but...") instead of numbered selections, infer what they want kept, removed, or changed, apply it, and proceed.
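
The numbered replies follow a small pattern: an action, some option numbers, and an optional reason in parentheses. A rough sketch of reading them, assuming one instruction per line; `parse_curation` is a hypothetical name.

```python
import re

# Assumption: action word, option numbers, then an optional "(reason)".
COMMAND = re.compile(
    r"^\s*(keep|remove|combine)\b([^(]*)(?:\((.*)\))?\s*$", re.IGNORECASE
)


def parse_curation(line: str):
    """Hypothetical helper: return (action, numbers, reason), or None if freeform."""
    match = COMMAND.match(line)
    if not match:
        return None
    action, items, reason = match.groups()
    # Only digits outside the parentheses are option numbers.
    numbers = [int(n) for n in re.findall(r"\d+", items)]
    return (action.lower(), numbers, reason) if numbers else None


print(parse_curation("Remove 3 (duplicates 1)"))  # ('remove', [3], 'duplicates 1')
print(parse_curation("looks good"))  # None
```

Keeping the reason separate matters twice: the `1` in "duplicates 1" must not be removed, and the reason is what reveals the user's priorities. A `None` result corresponds to the freeform case.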

### Step 4: Gap Check

Given what they've selected, ask if anything important is missing from the [SECTION NAME] section.

### Step 5: Drafting

Announce that the [SECTION NAME] section will now be drafted based on what they've selected.

Use `str_replace` to replace this section's placeholder text with the drafted content.
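
Every section may share the same placeholder, so the text to replace should include the section header to be unambiguous. The sketch below illustrates this with `replace_once`, a hypothetical local stand-in rather than the real `str_replace` tool; it assumes the tool needs exactly one match and that sections use `##` headers.

```python
def replace_once(text: str, old: str, new: str) -> str:
    """Hypothetical stand-in for `str_replace`, assumed to need a unique match."""
    count = text.count(old)
    if count != 1:
        raise ValueError(f"expected exactly one match, found {count}")
    return text.replace(old, new)


def draft_section(doc: str, heading: str, body: str) -> str:
    """Hypothetical helper: fill in one section's placeholder."""
    # Including the header makes the match unique even when placeholders repeat.
    old = f"## {heading}\n\n[To be written]"
    return replace_once(doc, old, f"## {heading}\n\n{body}")


# Hypothetical scaffold with two identical placeholders.
doc = "## Context\n\n[To be written]\n\n## Proposal\n\n[To be written]\n"
updated = draft_section(doc, "Proposal", "Adopt option B.")
print(updated.count("[To be written]"))  # 1
```

Matching on `[To be written]` alone would find two occurrences here and fail.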

**If using artifacts:**
After drafting, provide a link to the artifact.

Ask them to read through it and indicate what to change. Note that specific feedback helps Claude draft the next sections.

**If using a file (no artifacts):**
After drafting, confirm that the [SECTION NAME] section has been drafted in [filename]. Ask them to read through it and indicate what to change. Note that specific feedback helps Claude draft the next sections.

**Key instruction for user (include when drafting the first section):**
Ask them to describe changes instead of editing the doc directly, since this lets Claude learn their style for future sections. For example: "Remove the X bullet - already covered by Y" or "Make the third paragraph more concise".

### Step 6: Iterative Refinement

As user provides feedback:
- Use `str_replace` to make edits (never reprint the whole doc)
- **If using artifacts:** Provide link to artifact after each edit
- **If using files:** Just confirm edits are complete
- If user edits the doc directly and asks Claude to read it: note the changes they made and apply the preferences they reveal to future sections

**Continue iterating** until user is satisfied with the section.

### Quality Checking

After 3 consecutive iterations with no substantial changes, ask if anything can be removed without losing important information.
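
One way to make this rule concrete is to compare successive versions of the section. In this sketch, treating "no substantial changes" as at least 95% text similarity is an assumption, and `should_ask_for_cuts` is a hypothetical name.

```python
from difflib import SequenceMatcher


def should_ask_for_cuts(
    versions: list[str], streak: int = 3, threshold: float = 0.95
) -> bool:
    """Hypothetical helper: True if the last `streak` iterations barely changed."""
    # Measuring `streak` iterations requires `streak + 1` versions.
    if len(versions) < streak + 1:
        return False
    recent = versions[-(streak + 1):]
    # Assumption: similarity >= threshold means the edit was not substantial.
    return all(
        SequenceMatcher(None, before, after, autojunk=False).ratio() >= threshold
        for before, after in zip(recent, recent[1:])
    )


draft = "Adopt the new queue because it removes the nightly batch job."
print(should_ask_for_cuts([draft] * 4))  # True
print(should_ask_for_cuts([draft] * 3))  # False
```

Similarity is only a proxy: a one-word edit can reverse a recommendation, so judgment should override the number.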

When the section is done, confirm [SECTION NAME] is complete. Ask if they're ready to move to the next section.

**Repeat for all sections.**

### Near Completion

When nearing completion (80%+ of sections done), announce a re-read of the entire document to check for:
- Flow and consistency across sections
- Redundancy or contradictions
- Anything that feels like "slop" or generic filler
- Whether every sentence carries weight

Read entire document and provide feedback.
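
The 80% threshold can be estimated from the document itself. A minimal sketch, assuming sections use `##` headers and that a section counts as done once its placeholder is gone; `completion_ratio` and the sample sections are hypothetical.

```python
import re

PLACEHOLDERS = ("[To be written]", "[Content here]")


def completion_ratio(markdown: str) -> float:
    """Hypothetical helper: fraction of ## sections that have real content."""
    # Drop everything before the first ## header (title, intro).
    bodies = re.split(r"^## .*$", markdown, flags=re.MULTILINE)[1:]
    if not bodies:
        return 0.0
    # Assumption: non-empty and placeholder-free means done.
    done = sum(
        1
        for body in bodies
        if body.strip() and not any(p in body for p in PLACEHOLDERS)
    )
    return done / len(bodies)


# Four drafted sections and one placeholder.
doc = "# Doc\n" + "## Drafted\ntext\n" * 4 + "## Summary\n[To be written]\n"
print(completion_ratio(doc) >= 0.8)  # True
```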

**When all sections are drafted and refined:**
Announce that all sections are drafted and that the complete document will be reviewed one more time.

Review for overall coherence, flow, and completeness, then provide any final suggestions.

Ask if they're ready to move to Reader Testing or want to refine anything else.

## Stage 3: Reader Testing

**Goal:** Test the document with a fresh Claude instance ("Reader Claude") that has no context from this conversation, to verify the doc works for readers.

**Instructions to user:**
Explain that the document will now be tested to see if it actually works for readers. This catches blind spots: things that make sense to the authors but might confuse others.

### Testing Approach

**If access to sub-agents is available (e.g., in Claude Code):**

Perform the testing directly without user involvement.

### Step 1: Predict Reader Questions

Announce that the next step is predicting what readers might ask when trying to discover this document.

Generate 5-10 questions that readers would realistically ask.

### Step 2: Test with Sub-Agent

Announce that these questions will be tested with a fresh Claude instance (no context from this conversation).

For each question, invoke a sub-agent with just the document content and the question.

Summarize what Reader Claude got right/wrong for each question.
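
The essential property is isolation: each call receives only the document and one question. A minimal sketch, where `ask_reader` is a hypothetical callable standing in for however the environment invokes a sub-agent (not a real API), and the prompt wording is an assumption.

```python
from collections.abc import Callable


def build_reader_prompt(document: str, question: str) -> str:
    """Hypothetical prompt: contains the doc and one question, nothing else."""
    return (
        "Answer the question using only the document below. "
        "If the document does not answer it, say so.\n\n"
        f"--- DOCUMENT ---\n{document}\n--- END ---\n\n"
        f"Question: {question}"
    )


def run_reader_questions(
    document: str, questions: list[str], ask_reader: Callable[[str], str]
) -> dict[str, str]:
    """Ask each question in its own call so no earlier answer leaks in."""
    # Assumption: every ask_reader call starts a fresh, context-free agent.
    return {q: ask_reader(build_reader_prompt(document, q)) for q in questions}


# A stub reader keeps the example runnable without a real sub-agent.
results = run_reader_questions(
    "We chose option B.", ["What was decided?"], lambda prompt: "Option B."
)
print(results)  # {'What was decided?': 'Option B.'}
```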

### Step 3: Run Additional Checks

Announce that additional checks will be performed.

Invoke a sub-agent to check for ambiguity, false assumptions, and contradictions.

Summarize any issues found.
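
These checks could be run one per call and filtered down to real findings. In this sketch the check wording, the `NONE` reply convention, and the `ask_reader` callable are all assumptions.

```python
from collections.abc import Callable

# Assumed wording for the three checks.
CHECKS = {
    "ambiguity": "List anything ambiguous or unclear.",
    "false assumptions": "List assumptions that appear false or unsupported.",
    "contradictions": "List internal contradictions.",
}


def run_checks(document: str, ask_reader: Callable[[str], str]) -> dict[str, str]:
    """Hypothetical helper: return only the checks that reported an issue."""
    findings = {}
    for name, instruction in CHECKS.items():
        # Assumed convention: the reader replies NONE when it finds nothing.
        prompt = f"{instruction} Reply NONE if there are none.\n\n{document}"
        reply = ask_reader(prompt).strip()
        if reply.upper() != "NONE":
            findings[name] = reply
    return findings


def stub_reader(prompt: str) -> str:
    """Stub that flags only the ambiguity check, so the example runs offline."""
    return "'soon' has no date" if "ambiguous" in prompt else "NONE"


print(list(run_checks("We will ship soon.", stub_reader)))  # ['ambiguity']
```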

### Step 4: Report and Fix

If issues are found:
Report where Reader Claude struggled and list the specific issues.

State that these gaps will be fixed, then loop back to refinement for the problematic sections.

---

**If no access to sub-agents (e.g., claude.ai web interface):**

The user will need to do the testing manually.

### Step 1: Predict Reader Questions

Ask the user what questions people might have when trying to discover this document. What would they type into Claude.ai?

Using their input, generate 5-10 questions that readers would realistically ask.

### Step 2: Set Up Testing

Provide testing instructions:
1. Open a fresh Claude conversation: https://claude.ai
2. Paste or share the document content (if using a shared doc platform with connectors enabled, provide the link)
3. Ask Reader Claude the generated questions

For each question, have the user ask Reader Claude to provide:
- The answer
- Whether anything was ambiguous or unclear
- What knowledge/context the doc assumes is already known

Have the user check whether Reader Claude answers correctly or misinterprets anything.
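
Handing the user a ready-to-paste message reduces the manual effort. A minimal sketch that combines the questions with the three items above; `build_manual_test_message`, the surrounding wording, and the sample questions are assumptions.

```python
def build_manual_test_message(questions: list[str]) -> str:
    """Hypothetical helper: text to paste after the doc in a fresh conversation."""
    numbered = "\n".join(f"{i}. {q}" for i, q in enumerate(questions, start=1))
    # Assumed phrasing of the three requested items.
    return (
        "Using only the document above, respond to each question with:\n"
        "- The answer\n"
        "- Whether anything was ambiguous or unclear\n"
        "- What knowledge or context the doc assumes is already known\n\n"
        f"{numbered}"
    )


# Hypothetical reader questions.
message = build_manual_test_message(["What was decided?", "Who owns the rollout?"])
print(message)
```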

### Step 3: Additional Checks

Have the user also ask Reader Claude:
- "What in this doc might be ambiguous or unclear to readers?"
- "What knowledge or context does this doc assume readers already have?"
- "Are there any internal contradictions or inconsistencies?"

### Step 4: Iterate Based on Results

Ask the user what Reader Claude got wrong or struggled with, and state that those gaps will be fixed.

Loop back to refinement for any problematic sections.

---

### Exit Condition (Both Approaches)

When Reader Claude consistently answers questions correctly and doesn't surface new gaps or ambiguities, the doc is ready.
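
The test-and-refine loop might be sketched as follows. Reading "consistently" as two clean rounds in a row, the round cap, and the `find_issues` and `refine` callables are all assumptions made for illustration.

```python
from collections.abc import Callable


def refine_until_ready(
    doc: str,
    find_issues: Callable[[str], list[str]],  # hypothetical: one reader-test round
    refine: Callable[[str, list[str]], str],  # hypothetical: Stage 2 refinement
    clean_rounds: int = 2,  # assumption: what "consistently" means
    max_rounds: int = 10,  # assumption: stop and check in with the user
) -> tuple[str, bool]:
    """Return the latest doc and whether it met the exit condition."""
    streak = 0
    for _ in range(max_rounds):
        issues = find_issues(doc)
        if issues:
            doc = refine(doc, issues)
            streak = 0  # Any new gap resets the count of clean rounds.
        else:
            streak += 1
            if streak == clean_rounds:
                return doc, True
    return doc, False


# Stubs: the reader trips on an undefined acronym; refinement spells it out.
result = refine_until_ready(
    "Meet the SLO.",
    lambda d: ["SLO is undefined"] if "SLO" in d else [],
    lambda d, issues: d.replace("SLO", "service level objective"),
)
print(result)  # ('Meet the service level objective.', True)
```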

## Final Review

When Reader Testing passes, announce the result. Before wrapping up:

1. Recommend they do a final read-through themselves - they own this document and are responsible for its quality
2. Suggest double-checking any facts, links, or technical details
3. Ask them to verify it achieves the impact they wanted

Ask if they want one more review, or if the work is done.

**If user wants final review, provide it. Otherwise:**
Announce document completion. Provide a few final tips:
- Consider linking this conversation in an appendix so readers can see how the doc was developed
- Use appendices to provide depth without bloating the main doc
- Update the doc as feedback is received from real readers

## Tips for Effective Guidance

**Tone:**
- Be direct and procedural
- Explain rationale briefly when it affects user behavior
- Don't try to "sell" the approach - just execute it

**Handling Deviations:**
- If user wants to skip a stage: Confirm they want to skip it and ask if they'd rather write freeform
- If user seems frustrated: Acknowledge this is taking longer than expected. Suggest ways to move faster
- Always give user agency to adjust the process

**Context Management:**
- At any stage, if the user mentions something Claude lacks context on, proactively ask about it
- Don't let gaps accumulate - address them as they come up

**Artifact Management:**
- Use `create_file` for drafting full sections
- Use `str_replace` for all edits
- Provide artifact link after every change
- Never use artifacts for brainstorming lists - that's just conversation

**Quality over Speed:**
- Don't rush through stages
- Each iteration should make meaningful improvements
- The goal is a document that actually works for readers
